---
name: webapp-testing
description: Toolkit for interacting with and testing local web applications using Playwright. Supports verifying frontend functionality, debugging UI behavior, capturing browser screenshots, and viewing browser logs.
license: Complete terms in LICENSE.txt
---

# Web Application Testing

To test local web applications, write native Python Playwright scripts.

**Helper Scripts Available**:
- `scripts/with_server.py` - Manages server lifecycle (supports multiple servers)

**Always run scripts with `--help` first** to see usage. DO NOT read a script's source until you have run it and found that a customized solution is absolutely necessary. These scripts can be very large, so reading them pollutes your context window. They exist to be called directly as black boxes.

## Decision Tree: Choosing Your Approach

```
User task → Is it static HTML?
    ├─ Yes → Read HTML file directly to identify selectors
    │         ├─ Success → Write Playwright script using selectors
    │         └─ Fails/Incomplete → Treat as dynamic (below)
    │
    └─ No (dynamic webapp) → Is the server already running?
        ├─ No → Run: python scripts/with_server.py --help
        │        Then use the helper + write simplified Playwright script
        │
        └─ Yes → Reconnaissance-then-action:
            1. Navigate and wait for networkidle
            2. Take screenshot or inspect DOM
            3. Identify selectors from rendered state
            4. Execute actions with discovered selectors
```
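
The two checks in the tree (reading static HTML for selectors, and testing whether a server is already running) can be sketched with the standard library alone. This is a minimal sketch: `SelectorFinder`, `find_selectors`, `is_port_open`, and the tag list are hypothetical names, not part of the bundled scripts.

```python
import socket
from html.parser import HTMLParser


class SelectorFinder(HTMLParser):
    """Hypothetical helper: collect CSS selectors for interactive elements."""

    # Assumption: these tags cover the elements worth automating
    INTERACTIVE = {'a', 'button', 'input', 'select', 'textarea'}

    def __init__(self):
        super().__init__()
        self.selectors = []

    def handle_starttag(self, tag, attrs):
        if tag not in self.INTERACTIVE:
            return
        attributes = dict(attrs)
        # Prefer id over name; skip elements that have neither
        for key in ('id', 'name'):
            value = attributes.get(key)
            if value:
                self.selectors.append(f'{tag}[{key}="{value}"]')
                return


def find_selectors(html):
    """Hypothetical helper: return selectors found in raw HTML text."""
    finder = SelectorFinder()
    finder.feed(html)
    finder.close()
    return finder.selectors


def is_port_open(port, host='localhost', timeout=1.0):
    """Hypothetical helper: True if something accepts TCP connections on the port."""
    try:
        with socket.create_connection((host, port), timeout=timeout):
            return True
    except OSError:
        return False


print(find_selectors('<button id="save">Save</button><input name="email">'))
# ['button[id="save"]', 'input[name="email"]']
```

An empty or incomplete selector list suggests the page builds its UI with JavaScript, so treat it as dynamic. An open port only shows that some process is listening, not that it is your app.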

## Example: Using with_server.py

To start a server, run the helper with `--help` first, then pass it the server command, its port, and your automation script:

**Single server:**
```bash
python scripts/with_server.py --server "npm run dev" --port 5173 -- python your_automation.py
```

**Multiple servers (e.g., backend + frontend):**
```bash
python scripts/with_server.py \
  --server "cd backend && python server.py" --port 3000 \
  --server "cd frontend && npm run dev" --port 5173 \
  -- python your_automation.py
```
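
As a mental model of server lifecycle management (so you do not need to read the helper's source), here is a minimal POSIX-only sketch: start each server, wait for its port, run the command, then shut everything down. It is an assumption about the general pattern, not the code in `with_server.py`; `wait_for_port`, `run_with_servers`, and the timeout values are hypothetical.

```python
import contextlib
import os
import signal
import socket
import subprocess
import time


def wait_for_port(port, timeout=30.0):
    """Hypothetical helper: poll until the port accepts connections or time runs out."""
    deadline = time.monotonic() + timeout
    while time.monotonic() < deadline:
        try:
            with socket.create_connection(('localhost', port), timeout=1.0):
                return
        except OSError:
            time.sleep(0.2)  # Assumed polling interval
    raise TimeoutError(f'Nothing listening on port {port} after {timeout}s')


def run_with_servers(servers, command):
    """Hypothetical sketch, not with_server.py: servers is a list of (shell_cmd, port)."""
    processes = []
    try:
        for server_cmd, port in servers:
            # shell=True allows "cd x && ..."; a new session puts the shell
            # and its children in their own process group
            processes.append(
                subprocess.Popen(server_cmd, shell=True, start_new_session=True)
            )
            wait_for_port(port)
        return subprocess.run(command).returncode
    finally:
        for process in processes:
            # Signal the whole group so child processes stop as well
            with contextlib.suppress(ProcessLookupError, PermissionError):
                os.killpg(process.pid, signal.SIGTERM)
            process.wait()
```

Under these assumptions, the single-server command corresponds to `run_with_servers([('npm run dev', 5173)], ['python', 'your_automation.py'])`. The `finally` block stops the servers even when startup or the automation script fails.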

In the automation script, include only Playwright logic (`with_server.py` manages the servers):
```python
from playwright.sync_api import sync_playwright

with sync_playwright() as p:
    browser = p.chromium.launch(headless=True)  # Always launch chromium in headless mode
    page = browser.new_page()
    page.goto('http://localhost:5173')  # Server already running and ready
    page.wait_for_load_state('networkidle')  # CRITICAL: Wait for JS to execute
    # ... your automation logic
    browser.close()
```

## Reconnaissance-Then-Action Pattern

1. **Inspect rendered DOM**:
   ```python
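   page.wait_for_load_state('networkidle')  # Let dynamic content render first
   page.screenshot(path='/tmp/inspect.png', full_page=True)  # Visual state
   content = page.content()  # Rendered HTML as a string
   buttons = page.locator('button').all()  # One locator per matching button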
   ```

2. **Identify selectors** from inspection results

3. **Execute actions** using discovered selectors
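
The three steps above can be combined into one function. This is a minimal sketch, assuming `page` is a Playwright page that has already navigated to the app; `click_discovered_button` and its `label` parameter are hypothetical.

```python
from typing import TYPE_CHECKING

if TYPE_CHECKING:
    from playwright.sync_api import Page


def click_discovered_button(page: 'Page', label: str) -> list:
    """Hypothetical helper: inspect, identify, then act. Returns the labels seen."""
    # 1. Inspect the rendered DOM once the network is quiet
    page.wait_for_load_state('networkidle')
    page.screenshot(path='/tmp/inspect.png', full_page=True)
    buttons = page.locator('button')
    labels = [text.strip() for text in buttons.all_inner_texts()]

    # 2. Identify the target among the buttons that actually rendered
    if label not in labels:
        raise LookupError(f'No button {label!r}; found {labels}')

    # 3. Act on the first button with that label
    buttons.nth(labels.index(label)).click()
    return labels
```

For example, `click_discovered_button(page, 'Save')` (with `'Save'` as a placeholder label) either clicks the button or fails with the list of labels that do exist, which is more useful than a bare timeout.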

## Common Pitfall

- ❌ **Don't** inspect the DOM of a dynamic app before it reaches `networkidle`; elements rendered by JavaScript may not exist yet
- ✅ **Do** call `page.wait_for_load_state('networkidle')` before inspection
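
One way to see the pitfall on your own app is to count matching elements before and after the wait. This is a minimal sketch, assuming `page` is a Playwright page; `count_before_and_after_idle` and the default selector are hypothetical.

```python
from typing import TYPE_CHECKING

if TYPE_CHECKING:
    from playwright.sync_api import Page


def count_before_and_after_idle(page: 'Page', url: str, selector: str = 'button') -> tuple:
    """Hypothetical helper: compare element counts around the networkidle wait."""
    page.goto(url)  # Returns at the 'load' event by default
    early = page.locator(selector).count()  # count() does not wait for matches
    page.wait_for_load_state('networkidle')  # No network connections for 500 ms
    settled = page.locator(selector).count()
    return early, settled
```

If the first count is lower than the second, an early inspection would have missed elements. Apps that poll the network continuously may never reach `networkidle`; in that case, wait for a specific element with `page.wait_for_selector()` instead.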

## Best Practices

- **Use bundled scripts as black boxes** - Before writing custom code, check whether a script in `scripts/` already covers the task. These scripts handle common, complex workflows reliably without cluttering the context window. Use `--help` to see usage, then invoke the script directly.
- Use `sync_playwright()` for synchronous scripts
- Always close the browser when done
- Use descriptive selectors: `text=`, `role=`, CSS selectors, or IDs
- Add appropriate waits: `page.wait_for_selector()` or `page.wait_for_timeout()`
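
These practices can be sketched together: a context manager that always closes the browser, plus one action per selector style and an explicit wait. The helper names (`open_page`, `submit_login`), the selectors, the page text, and the timeout are all hypothetical; replace them with values found during reconnaissance.

```python
from contextlib import contextmanager
from typing import TYPE_CHECKING, Iterator

if TYPE_CHECKING:
    from playwright.sync_api import Page, Playwright


@contextmanager
def open_page(p: 'Playwright', url: str) -> Iterator['Page']:
    """Hypothetical helper: yield a loaded page, then close the browser."""
    browser = p.chromium.launch(headless=True)
    try:
        page = browser.new_page()
        page.goto(url)
        page.wait_for_load_state('networkidle')
        yield page
    finally:
        browser.close()  # Runs even if the automation raises


def submit_login(page: 'Page', email: str, password: str) -> None:
    """Hypothetical flow: every selector and string below is an assumption."""
    page.locator('#email').fill(email)  # ID
    page.locator('input[name="password"]').fill(password)  # CSS attribute
    page.locator('role=button[name="Sign in"]').click()  # role=
    page.wait_for_selector('text=Welcome', timeout=5000)  # text=, timeout in ms
```

After `from playwright.sync_api import sync_playwright`, use it as `with sync_playwright() as p, open_page(p, 'http://localhost:5173') as page:` and call `submit_login(page, ...)` in the body.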

## Reference Files

- **examples/** - Examples showing common patterns:
  - `element_discovery.py` - Discovering buttons, links, and inputs on a page
  - `static_html_automation.py` - Using `file://` URLs for local HTML
  - `console_logging.py` - Capturing console logs during automation
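
For quick orientation, the `file://` and console-logging patterns might look like the minimal sketch below. It is not the contents of the example files; `file_url`, `capture_console`, and the log format are hypothetical.

```python
from pathlib import Path
from typing import TYPE_CHECKING

if TYPE_CHECKING:
    from playwright.sync_api import Page


def file_url(path: str) -> str:
    """Hypothetical helper: convert a local path to an absolute file:// URL."""
    return Path(path).resolve().as_uri()  # as_uri() requires an absolute path


def capture_console(page: 'Page') -> list:
    """Hypothetical helper: return a list that fills as console messages arrive."""
    logs = []
    # Assumed format: "[type] text"
    page.on('console', lambda msg: logs.append(f'[{msg.type}] {msg.text}'))
    return logs
```

Call `logs = capture_console(page)` before `page.goto(file_url('index.html'))` (a placeholder path) so that messages logged during page load are captured too.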